# pyright-lsp

Python language server (Pyright) for Claude Code, providing static type checking and code intelligence.

## Supported Extensions

`.py` (source files), `.pyi` (type stubs)

## Installation

Install Pyright globally via npm:

```bash
npm install -g pyright
```

Or with pip:

```bash
pip install pyright
```

Or with pipx (recommended for CLI tools):

```bash
pipx install pyright
```
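
To confirm the install worked, you can check that the executables are on your `PATH` and run a quick type check. This is a minimal sketch. The `pyright-langserver` executable ships alongside `pyright`. The `check_on_path` helper and the `demo.py` file are hypothetical names used only for illustration.

```bash
# Hypothetical helper: report where each given command lives.
# Returns non-zero if any of them is missing from PATH.
check_on_path() {
  local rc=0 cmd location
  for cmd in "$@"; do
    if location=$(command -v "$cmd"); then
      echo "found: $cmd ($location)"
    else
      echo "missing: $cmd"
      rc=1
    fi
  done
  return "$rc"
}

if check_on_path pyright pyright-langserver; then
  # Write a throwaway file (hypothetical name) with a deliberate type error.
  demo_dir=$(mktemp -d)
  printf 'count: int = "three"\n' > "$demo_dir/demo.py"

  # Pyright exits non-zero when it reports errors, which is expected here.
  pyright "$demo_dir/demo.py" || true
  rm -r "$demo_dir"
else
  echo "Add the installer's bin directory to PATH and try again."
fi
```

A working install should report an error for assigning a string to the `int` variable `count`. If a command is missing after a pipx install, `pipx ensurepath` adds the pipx bin directory to `PATH` for new shell sessions.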

## More Information

- [Pyright on npm](https://www.npmjs.com/package/pyright)
- [Pyright on PyPI](https://pypi.org/project/pyright/)
- [GitHub Repository](https://github.com/microsoft/pyright)
